# Classification with Claude

Learn how to use Claude for classification tasks, especially those with complex business rules and limited training data.

## Contents

- `guide.ipynb`: Main tutorial notebook
- `data/`: Data files used for examples and testing
- `evaluation/`: Evaluation scripts using Promptfoo

For evaluation instructions, see `evaluation/README.md`.
