# Evaluations with Promptfoo



### Prerequisites
To use Promptfoo you need Node.js and npm installed on your system. For installation instructions, follow [this guide](https://docs.npmjs.com/downloading-and-installing-node-js-and-npm).  

You can install Promptfoo using npm or run it directly using npx. In this guide we will use npx.  

*Note: For this example you do not need to run `npx promptfoo@latest init`, because this directory already contains an initialized `promptfooconfig.yaml` file.*  

See the official docs [here](https://www.promptfoo.dev/docs/getting-started).  



### Getting Started
The evaluation is orchestrated by the `promptfooconfig.yaml` file. In this file we define the following sections:

- Prompts
    - Promptfoo enables you to import prompts in many different formats. You can read more about this [here](https://www.promptfoo.dev/docs/configuration/parameters).
    - In this example we load 3 prompts from the `prompts.py` file, the same ones used in `guide.ipynb`:
        - The functions are identical to those in `guide.ipynb`, except that they return the prompt instead of calling the Claude API. Promptfoo then handles calling the API and storing the results.
        - You can read more about prompt functions [here](https://www.promptfoo.dev/docs/configuration/parameters#prompt-functions). Using Python allows us to reuse the `VectorDB` class defined in `vectordb.py`, which is necessary for RAG.
- Providers
    - With Promptfoo you can connect to many LLMs across different platforms; see [here for more](https://www.promptfoo.dev/docs/providers). In `guide.ipynb` we used Claude Haiku with default sampling settings. The checked-in Promptfoo configuration is the recorded temperature sweep on `claude-haiku-4-5`. Current models reject a non-default `temperature`, so to re-run it on Claude Haiku 5.5, drop the `temperature` lines and compare models instead.
- Tests
    - We use the same data as `guide.ipynb`, which can be found in [`dataset.csv`](./dataset.csv).
    - Promptfoo has a wide array of built-in tests, which can be found [here](https://www.promptfoo.dev/docs/configuration/expected-outputs/deterministic).
    - In this example we define tests in two places: `dataset.csv` holds the condition that changes with each row, and `promptfooconfig.yaml` holds the conditions that are consistent across all test cases. Read more about this [here](https://www.promptfoo.dev/docs/configuration/parameters/#import-from-csv).
- Transform
    - In the `defaultTest` section we define a transform function. This is a Python function that extracts the specific output we want to test from the LLM response.
- Output
    - We define the path for the output file. Promptfoo can output results in many formats ([see here](https://www.promptfoo.dev/docs/configuration/parameters/#output-file)). Alternatively, you can use Promptfoo's web UI ([see here](https://www.promptfoo.dev/docs/usage/web-ui)).
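
The prompt functions described under Prompts can be sketched as follows. This is a minimal illustration, not the contents of `prompts.py`: the function name `simple_prompt`, the `text` column, the category labels, and the prompt wording are all hypothetical. It also assumes Promptfoo passes a `context` dictionary whose `vars` key holds the current dataset row.

```python
# Hypothetical labels, for illustration only.
CATEGORIES = ["Billing", "Claims"]


def simple_prompt(context: dict) -> str:
    """Hypothetical prompt function: return the prompt text without calling any API."""
    # Assumption: context["vars"] holds the dataset row, with a hypothetical "text" column.
    text = context["vars"]["text"]
    category_list = "\n".join(f"- {name}" for name in CATEGORIES)
    return (
        "Classify the text into one of these categories:\n"
        f"{category_list}\n\n"
        f"<text>{text}</text>\n\n"
        "Respond with the category inside <category></category> tags."
    )
```

Because the function only builds a string, Promptfoo can send the same prompt to every provider in the config.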
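
The per-row tests described under Tests can be pictured with a small sketch that builds a CSV where each row carries its own assertion. It assumes Promptfoo's `__expected` column and `contains:` assertion prefix; the helper `build_dataset`, the `text` column, and the sample row are hypothetical and may not match the layout of `dataset.csv`.

```python
import csv
import io


def build_dataset(rows: list[tuple[str, str]]) -> str:
    """Hypothetical helper: turn (text, label) pairs into CSV text with one assertion per row."""
    buffer = io.StringIO()
    # Assumption: "__expected" is the per-row assertion column; "text" is a hypothetical variable name.
    writer = csv.DictWriter(buffer, fieldnames=["text", "__expected"], lineterminator="\n")
    writer.writeheader()
    for text, label in rows:
        # Assumption: "contains:<label>" passes when the output includes the label.
        writer.writerow({"text": text, "__expected": f"contains:{label}"})
    return buffer.getvalue()


print(build_dataset([("Why was I charged twice?", "Billing")]), end="")
# text,__expected
# Why was I charged twice?,contains:Billing
```

The expected label differs for every row, which is why it belongs in the CSV rather than in `promptfooconfig.yaml`.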
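
The transform function described under Transform could look like the sketch below. It assumes Promptfoo calls a Python function named `get_transform(output, context)` and that the model wraps its answer in hypothetical `<category>` tags; the transform used in this directory may extract its output differently.

```python
import re


def get_transform(output: str, context: dict) -> str:
    """Extract the label to test from the raw LLM response.

    Assumption: the get_transform(output, context) name and signature.
    The context argument is unused in this sketch.
    """
    # Assumption: the label is wrapped in hypothetical <category> tags.
    match = re.search(r"<category>(.*?)</category>", output, re.DOTALL)
    # Fall back to the full response (stripped) when the tags are missing.
    return match.group(1).strip() if match else output.strip()
```

Returning the raw response when no tags are found keeps malformed outputs visible in the results instead of raising an error.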


### Run the eval

To get started with Promptfoo, open your terminal and navigate to this directory (`./evaluation`).

Before running your evaluation, you must define the following environment variables:

`export ANTHROPIC_API_KEY=YOUR_API_KEY`  
`export VOYAGE_API_KEY=YOUR_API_KEY`
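
To confirm both variables are set before starting a run, a minimal check might look like this. The helper `missing_keys` is hypothetical and is not part of this directory or of Promptfoo.

```python
import os
from collections.abc import Mapping

REQUIRED_KEYS = ("ANTHROPIC_API_KEY", "VOYAGE_API_KEY")


def missing_keys(env: Mapping[str, str]) -> list[str]:
    """Hypothetical helper: list required keys that are unset, empty, or still the placeholder."""
    return [name for name in REQUIRED_KEYS if env.get(name, "") in ("", "YOUR_API_KEY")]


if __name__ == "__main__":
    missing = missing_keys(os.environ)
    print(f"Missing: {', '.join(missing)}" if missing else "All required keys are set.")
```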

From the `evaluation` directory, run the following command.  

`npx promptfoo@latest eval`

To increase the number of concurrent requests (default = 4), pass the `-j` flag. The following command uses 25.  

`npx promptfoo@latest eval -j 25`  

When the evaluation is complete, the terminal will print the results for each row in the dataset.

You can now go back to `guide.ipynb` to analyze the results!


